---
title: Claude Fable 5
url: https://platform.claude.com/docs/en/models/fable-5/overview
description: "Claude Fable 5 reference: lifecycle status, model IDs on every platform, context window, output limits, pricing, and migration resources. Claude Fable 5 is a legacy model, and Claude Fable 5.2 is the current Fable model."
---

**Legacy.** Released June 9, 2026.

Claude Fable 5 is still available, but consider migrating to Claude Fable 5.2, the current Fable model. [See Claude Fable 5.2](https://platform.claude.com/docs/en/models/fable-5-2/overview) · [Migrate to Claude Fable 5.2](https://platform.claude.com/docs/en/models/fable-5-2/migration-guide#migrating-from-claude-fable-5-to-claude-fable-5-2)

Model ID: `claude-fable-5`

Context window: 1M tokens · Max output: 128K tokens · Input pricing: $10 / MTok · Output pricing: $50 / MTok

[Announcement](https://www.anthropic.com/news/claude-fable-5-mythos-5)

## Fable versus Mythos

[Claude Mythos 5](https://platform.claude.com/docs/en/models/mythos-5/overview) is offered separately for defensive cybersecurity workflows and is available only to organizations verified through Anthropic’s verification programs, such as the [Cyber Verification Program](https://support.claude.com/en/articles/14604842). It shares Claude Fable 5’s specifications and pricing.

## How it compares to the current lineup

| Model | Context | Max output | Price / MTok | Thinking | Default effort | Knowledge cutoff |
| :---- | :---- | :---- | :---- | :---- | :---- | :---- |
| [Claude Fable 5.2](https://platform.claude.com/docs/en/models/fable-5-2/overview) | 1M | 128K | $8 / $40 | Adaptive (always on) | `high` | Jun 2026 |
| **Claude Fable 5** (this model) | 1M | 128K | $10 / $50 | Adaptive (always on) | `high` | Jan 2026 |
| [Claude Opus 5.6](https://platform.claude.com/docs/en/models/opus-5-6/overview) | 1M | 128K | $4 / $20 | Adaptive (always on) | `medium` | Oct 2026 |
| [Claude Sonnet 5.6](https://platform.claude.com/docs/en/models/sonnet-5-6/overview) | 1M | 128K | $2 / $10 | Adaptive (always on) | `medium` | Oct 2026 |
| [Claude Haiku 5.5](https://platform.claude.com/docs/en/models/haiku-5-5/overview) | 1M | 128K | From $0.10 / $0.50 | Adaptive | `medium` | Jun 2026 |

* **Context:** 1M tokens is roughly 555k words or 2.5M Unicode characters on the current tokenizer (introduced with Claude Opus 4.7). Models released before Claude Opus 4.7 fit about 750k words in 1M tokens; at that earlier ratio, 200k tokens is roughly 150k words.
* **Max output:** The limit on the synchronous Messages API. On the Message Batches API, Claude Opus 5.5, Claude Opus 5, Claude Sonnet 5.5, Claude Sonnet 5, Claude Haiku 5.5, Claude Opus 4.8, Claude Opus 4.7, Claude Opus 4.6, and Claude Sonnet 4.6 support up to 300k output tokens with the `output-300k-2026-03-24` beta header.
* **Price / MTok:** Base price per million tokens, shown as input / output. Batch API requests are 50% off. Prompt cache reads cost 10% of the base input price (2.5% on Claude Fable 5.2, Claude Mythos 5.2, Claude Fable 5.1, and Claude Mythos 5.1; 5% on Claude Opus 5.6, Claude Opus 5.5, Claude Sonnet 5.6, and Claude Sonnet 5.5). See [Pricing](https://platform.claude.com/docs/en/about-claude/pricing) for the full list.
* **Thinking:** Adaptive thinking lets the model decide how much to think, steered by the effort setting. Extended thinking is the manual `budget_tokens` mode on earlier models.
* **Default effort:** The effort parameter’s default on the Claude API. Models without a value don’t support the parameter.
* **Knowledge cutoff:** The reliable knowledge cutoff, meaning the date through which the model’s knowledge is most extensive and reliable.
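Because cache read rates differ by model, the base prices alone can understate the cost gap for cache-heavy workloads. The following is a minimal sketch that prices one workload across the lineup using the rates on this page. The `workload_cost` helper and the token volumes are hypothetical, cache writes and batch discounts are ignored, every model is assumed to use the same number of tokens, and Claude Haiku 5.5 is omitted because only a starting price is listed.

```python
from decimal import Decimal

# Model -> (input $/MTok, output $/MTok, cache read price as a fraction of input).
LINEUP = {
    "Claude Fable 5.2": (Decimal("8"), Decimal("40"), Decimal("0.025")),
    "Claude Fable 5": (Decimal("10"), Decimal("50"), Decimal("0.10")),
    "Claude Opus 5.6": (Decimal("4"), Decimal("20"), Decimal("0.05")),
    "Claude Sonnet 5.6": (Decimal("2"), Decimal("10"), Decimal("0.05")),
}


def workload_cost(model: str, fresh_in: int, cached_in: int, out: int) -> Decimal:
    """Hypothetical helper: dollar cost for volumes given in millions of tokens."""
    input_price, output_price, read_fraction = LINEUP[model]
    return (
        fresh_in * input_price  # uncached input at the base rate
        + cached_in * input_price * read_fraction  # cache reads at the reduced rate
        + out * output_price
    )


# Assumed workload: 2 MTok uncached input, 8 MTok cache reads, 1 MTok output.
for name in LINEUP:
    print(f"{name}: ${workload_cost(name, 2, 8, 1):.2f}")
# Claude Fable 5.2: $57.60
# Claude Fable 5: $78.00
# Claude Opus 5.6: $29.60
# Claude Sonnet 5.6: $14.80
```

Under these assumptions, Claude Fable 5.2 costs about 26% less than Claude Fable 5, compared with the 20% gap in base prices.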

## Specifications

### Model IDs

| Platform | Model ID |
| :---- | :---- |
| Claude API | `claude-fable-5` |
| [Amazon Bedrock](https://platform.claude.com/docs/en/build-with-claude/claude-in-amazon-bedrock) | `anthropic.claude-fable-5` |
| [Amazon Bedrock (bedrock-runtime)](https://platform.claude.com/docs/en/build-with-claude/claude-on-amazon-bedrock-legacy) | `global.anthropic.claude-fable-5` |
| [Claude Models on Google Cloud (Google managed)](https://platform.claude.com/docs/en/build-with-claude/claude-models-on-google-cloud/google-managed) | `claude-fable-5` |
| [Microsoft Foundry](https://platform.claude.com/docs/en/build-with-claude/claude-in-microsoft-foundry) | `claude-fable-5` |
| [Claude Platform on AWS](https://platform.claude.com/docs/en/build-with-claude/claude-platform-on-aws) | `claude-fable-5` |
| [Claude Models on Google Cloud (Anthropic managed)](https://platform.claude.com/docs/en/build-with-claude/claude-models-on-google-cloud/anthropic-managed) | `claude-fable-5` |
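Only the two Amazon Bedrock entries use a prefixed ID, so an application that targets several platforms can keep the mapping in one place. This is a minimal sketch: the model IDs come from the table above, while the platform keys and the `model_id` helper are hypothetical names, not part of any SDK.

```python
# Platform keys are hypothetical labels; the values are the documented model IDs.
MODEL_IDS = {
    "claude_api": "claude-fable-5",
    "bedrock": "anthropic.claude-fable-5",
    "bedrock_runtime": "global.anthropic.claude-fable-5",
    "google_managed": "claude-fable-5",
    "foundry": "claude-fable-5",
    "platform_on_aws": "claude-fable-5",
    "google_anthropic_managed": "claude-fable-5",
}


def model_id(platform: str) -> str:
    """Hypothetical helper: return the Claude Fable 5 ID for a platform key."""
    if platform not in MODEL_IDS:
        # Raise instead of defaulting, so a mistyped key can't select the wrong ID.
        raise ValueError(f"unknown platform: {platform!r}")
    return MODEL_IDS[platform]


print(model_id("bedrock_runtime"))  # global.anthropic.claude-fable-5
```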

### Pricing

| Feature | Value |
| :---- | :---- |
| Input | $10 / MTok |
| Output | $50 / MTok |
| [5m cache write](https://platform.claude.com/docs/en/build-with-claude/prompt-caching) | $12.50 / MTok |
| [1h cache write](https://platform.claude.com/docs/en/build-with-claude/prompt-caching) | $20 / MTok |
| [Cache read](https://platform.claude.com/docs/en/build-with-claude/prompt-caching) | $1 / MTok |
| [Batch API](https://platform.claude.com/docs/en/build-with-claude/batch-processing) | 50% discount on input and output |

[Full price list](https://platform.claude.com/docs/en/about-claude/pricing)
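A cache write costs more than plain input, so caching pays off only after enough reads. This sketch uses the prices above to find how many reads of the same prefix make caching cheaper than resending it uncached. It assumes every read lands before the cache entry expires and that the prefix is written once; `reads_to_pay_off` is a hypothetical helper.

```python
from decimal import Decimal

# Claude Fable 5 prices in $/MTok.
INPUT = Decimal("10")
WRITE_5M = Decimal("12.50")
WRITE_1H = Decimal("20")
CACHE_READ = Decimal("1")


def reads_to_pay_off(write_price: Decimal) -> int:
    """Hypothetical helper: fewest cache reads that make caching strictly cheaper.

    Assumption: one write, and every later request hits the cache.
    """
    reads = 0
    # Cached: one write plus `reads` reads. Uncached: reads + 1 full-price sends.
    while write_price + reads * CACHE_READ >= (reads + 1) * INPUT:
        reads += 1
    return reads


print(reads_to_pay_off(WRITE_5M))  # 1  ($13.50 cached vs. $20 uncached per MTok)
print(reads_to_pay_off(WRITE_1H))  # 2  ($22 cached vs. $30 uncached per MTok)
```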

### Capabilities

| Feature | Value |
| :---- | :---- |
| [Context window](https://platform.claude.com/docs/en/build-with-claude/context-windows) | 1M tokens |
| Max output | 128K tokens |
| [Thinking](https://platform.claude.com/docs/en/build-with-claude/thinking) | Adaptive (always on) |
| [Default effort](https://platform.claude.com/docs/en/build-with-claude/effort) | `high` |
| Input → output | Text and images → text |
| Reliable knowledge cutoff | Jan 2026 |
| Training data cutoff | Jan 2026 |
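The context and output limits can be combined into a rough check before sending a long document. This sketch assumes that 128K means 128,000 tokens, that the output budget shares the context window with the input, and that text follows the approximate ratio of 555k words per 1M tokens. Both helpers are hypothetical, and real token counts vary with the content.

```python
CONTEXT_WINDOW = 1_000_000
MAX_OUTPUT = 128_000  # assumption: 128K is read as 128,000 tokens
WORDS_PER_MTOK = 555_000  # approximate ratio for the current tokenizer


def estimate_tokens(words: int) -> int:
    """Hypothetical helper: approximate token count, rounded up."""
    return -(-words * 1_000_000 // WORDS_PER_MTOK)  # integer ceiling division


def likely_fits(words: int, output_budget: int) -> bool:
    """Hypothetical helper: check both the output cap and the context window."""
    if output_budget > MAX_OUTPUT:
        return False
    # Assumption: input and output tokens share the same context window.
    return estimate_tokens(words) + output_budget <= CONTEXT_WINDOW


print(estimate_tokens(111_000))  # 200000
print(likely_fits(400_000, MAX_OUTPUT))  # True
print(likely_fits(500_000, MAX_OUTPUT))  # False
```

Treat the result as a first filter, and leave headroom when a request is close to the limit.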

### Availability

| Feature | Value |
| :---- | :---- |
| [Status](https://platform.claude.com/docs/en/about-claude/model-deprecations) | Active (legacy) |
| Released | June 9, 2026 |
| Retirement | Not sooner than June 9, 2027 |
| Platforms | Claude API, [Amazon Bedrock](https://platform.claude.com/docs/en/build-with-claude/claude-in-amazon-bedrock), [Amazon Bedrock (bedrock-runtime)](https://platform.claude.com/docs/en/build-with-claude/claude-on-amazon-bedrock-legacy), [Claude Models on Google Cloud (Google managed)](https://platform.claude.com/docs/en/build-with-claude/claude-models-on-google-cloud/google-managed), [Microsoft Foundry](https://platform.claude.com/docs/en/build-with-claude/claude-in-microsoft-foundry), [Claude Platform on AWS](https://platform.claude.com/docs/en/build-with-claude/claude-platform-on-aws), [Claude Models on Google Cloud (Anthropic managed)](https://platform.claude.com/docs/en/build-with-claude/claude-models-on-google-cloud/anthropic-managed) |
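The retirement entry is a lower bound, not a scheduled date, so it works best as a planning deadline. One possible sketch is a check that flags when that earliest date is near; the 90-day lead time and the `should_plan_migration` helper are assumptions, not an Anthropic recommendation.

```python
from datetime import date

# Retirement happens no sooner than this date; the actual date may be later.
EARLIEST_RETIREMENT = date(2027, 6, 9)


def should_plan_migration(today: date, lead_days: int = 90) -> bool:
    """Hypothetical helper: True once the earliest retirement date is within
    `lead_days` (an assumed lead time) or has already passed."""
    return (EARLIEST_RETIREMENT - today).days <= lead_days


print(should_plan_migration(date(2026, 6, 9)))  # False (365 days remain)
print(should_plan_migration(date(2027, 4, 1)))  # True (69 days remain)
```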

## Resources

<CardGroup cols={3}>
  <Card title="Migrate to Claude Fable 5.2" icon="arrows-left-right" href="https://platform.claude.com/docs/en/models/fable-5-2/migration-guide#migrating-from-claude-fable-5-to-claude-fable-5-2">
    What changes when moving from Claude Fable 5 to Claude Fable 5.2.
  </Card>

  <Card title="Claude Fable 5.2" icon="arrow-right" href="https://platform.claude.com/docs/en/models/fable-5-2/overview">
    The current Fable model: overview, specs, and resources.
  </Card>

  <Card title="Prompting Claude Fable 5" icon="lightbulb" href="https://platform.claude.com/docs/en/build-with-claude/prompt-engineering/prompting-claude-fable-5">
    Model-specific prompting guidance for long-horizon and agentic work.
  </Card>

  <Card title="Refusals and fallback" icon="shield" href="https://platform.claude.com/docs/en/build-with-claude/refusals-and-fallback">
    Handle classifier refusals and retry on another Claude model with the `fallbacks` parameter.
  </Card>
</CardGroup>

## Reference

<CardGroup cols={3}>
  <Card title="System prompt" icon="text" href="https://platform.claude.com/docs/en/release-notes/system-prompts/overview#claude-fable-5">
    The system prompt Claude Fable 5 uses on claude.ai and the Claude apps.
  </Card>

  <Card title="System card" icon="file" href="https://www.anthropic.com/claude-fable-5-mythos-5-system-card">
    Safety evaluations and deployment decisions for Claude Fable 5 and Claude Mythos 5.
  </Card>

  <Card title="Pricing" icon="coins" href="https://platform.claude.com/docs/en/about-claude/pricing">
    Full price list, including batch discounts and prompt caching rates.
  </Card>

  <Card title="Model IDs and versioning" icon="fingerprint" href="https://platform.claude.com/docs/en/about-claude/models/model-ids-and-versions">
    How model IDs, aliases, and pinned snapshots work.
  </Card>

  <Card title="Model deprecations" icon="clock" href="https://platform.claude.com/docs/en/about-claude/model-deprecations">
    Lifecycle status and retirement commitments for every Claude model.
  </Card>
</CardGroup>